# cma-dispatcher

`cma-dispatcher` runs once per CMA environment per Kubernetes namespace.
It polls the environment's work queue with the environment key, gives each session its own sandbox pod through [Kubernetes Agent Sandbox](https://github.com/kubernetes-sigs/agent-sandbox), hands that pod the work item's secret payload (which embeds the session-scoped token), and acks the work item only after the pod has collected it.
Only the dispatcher ever holds the environment key, and a sandbox pod's `worker` container holds nothing the dispatcher accepts.

How a session gets its Sandbox, and how its pod proves its identity, depends on `-claim-mode`.
On the claim path (`sandbox_claim`) the dispatcher creates a SandboxClaim and the pod authenticates with a projected service-account token the dispatcher verifies with a Kubernetes TokenReview.
The GKE add-on serves SandboxClaims, but its admission policy bans every kubelet-issued credential in a sandbox pod, so it needs the direct path.
On the direct path (`direct`) the dispatcher creates the Sandbox itself and stores a fresh per-sandbox nonce in a Secret that only the `fetch` container reads, through an env `valueFrom`; the pod presents that nonce, and the dispatcher accepts it only from the address of the sandbox's own Running pod.
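
A minimal sketch of that direct-path identity check, to show how the nonce, the peer address and the pod's state combine.
The `sandbox` record and the function name are for illustration, not the dispatcher's own types.

```go
package main

import (
	"crypto/subtle"
	"net"
)

// sandbox is a hypothetical in-memory record of one live sandbox.
type sandbox struct {
	nonce   string
	podUID  string
	podIP   string
	running bool
}

// authorize resolves a request to a pod UID, refusing anything ambiguous.
func authorize(live []sandbox, nonce, remoteAddr string) (string, bool) {
	host, _, err := net.SplitHostPort(remoteAddr)
	if err != nil || nonce == "" {
		return "", false
	}
	peer := net.ParseIP(host)
	if peer == nil {
		return "", false
	}
	var found sandbox
	matches := 0
	for _, s := range live {
		// Compare in constant time, and against every entry.
		if subtle.ConstantTimeCompare([]byte(s.nonce), []byte(nonce)) == 1 {
			found = s
			matches++
		}
	}
	if matches != 1 || !found.running || !peer.Equal(net.ParseIP(found.podIP)) {
		return "", false
	}
	return found.podUID, true
}
```

In this sketch a leaked nonce is not enough by itself, because the request must also arrive from the pod's own address.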

## Build

```sh
cd sandboxes
go build -o bin/cma-dispatcher ./dispatcher/cmd/cma-dispatcher
go test ./...
```

## Run

`cma-dispatcher` (or `cma-dispatcher serve`) runs the loop.
It exits non-zero at startup unless `work/stats` succeeds for `ANTHROPIC_ENVIRONMENT_ID` at `ANTHROPIC_BASE_URL`; it never retries against another host.
Before sending any request, both `serve` and `preflight` refuse an `ANTHROPIC_BASE_URL` that is not a URL with a host, or that has an `@` after a `/`, `?` or `#`; neither shows the refused value.
The dispatcher's own requests leave out a user name and password written ahead of the host, so an error that quotes a request's URL cannot leak them.
Sandboxes receive the URL whole, user name and password included.
In a user name or password, write `/` as `%2F`, `?` as `%3F` and `#` as `%23`, because a raw one ends the host: `http://user:123/rest@host` reads as the host `user` and the port 123.
After the host, write `@` as `%40`: `http://host/@tenant` is refused too, because its host cannot be told apart from such a user name.
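
These URL rules can be sketched as below; `checkBaseURL` and its error text are hypothetical, and the dispatcher's own check may differ in detail.

```go
package main

import (
	"errors"
	"net/url"
	"strings"
)

// errBaseURL never quotes the value, since it may hold a password.
var errBaseURL = errors.New("ANTHROPIC_BASE_URL is not usable")

// checkBaseURL (hypothetical) validates raw and returns it without user info,
// for use in the dispatcher's own requests.
func checkBaseURL(raw string) (string, error) {
	u, err := url.Parse(raw)
	if err != nil || u.Hostname() == "" {
		// Drop err: url.Parse errors quote the input.
		return "", errBaseURL
	}
	_, rest, ok := strings.Cut(raw, "://")
	if !ok {
		return "", errBaseURL
	}
	// A raw '@' after the first '/', '?' or '#' makes the host ambiguous.
	if i := strings.IndexAny(rest, "/?#"); i >= 0 && strings.Contains(rest[i:], "@") {
		return "", errBaseURL
	}
	u.User = nil
	return u.String(), nil
}
```

With a URL that passes, `serve` goes on to the `work/stats` check.
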
Once `work/stats` succeeds, `serve` lists every SandboxClaim carrying `anthropic.com/session-id`, deletes the ones whose session the API reports terminated or missing, and starts polling.
Each claim it keeps is picked up from where the previous process left it.
Only the pod the claim's last recorded handoff went to can be running the session's work: if that pod's worker has exited since, the sandbox is suspended, and if it is still running, the pod is watched.
Any other claim is watched as awaiting the session's next pod: a claim whose pod is gone, has not started its worker, or is not the pod the handoff went to, and a claim with no recorded handoff, whose work item was never collected.
When that next pod appears, the exit rule of step 5 below applies, and the redelivered work item resumes the suspended sandbox.
This recovery runs once per process, so reads are retried and a failed suspend keeps the watch: a session dropped here would stay unwatched for the life of the process.
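
The startup decision for each kept claim reduces to a small function.
This is a sketch: the types and names are hypothetical, and it assumes an exit is detected from the recorded restart count or a terminated state, as in steps 4 and 5.

```go
package main

// handoff is the record kept on the claim: pod UID and worker restart count.
type handoff struct {
	podUID   string
	restarts int
}

// pod is a hypothetical summary of the claim's current pod.
type pod struct {
	uid           string
	workerStarted bool // the worker has started at least once
	terminated    bool // the worker is in a terminated state
	restarts      int
}

const (
	suspend      = "suspend"
	watchPod     = "watch pod"
	awaitNextPod = "await next pod"
)

// recoverClaim picks the startup action; a nil argument means "none found".
func recoverClaim(h *handoff, p *pod) string {
	if h == nil || p == nil || p.uid != h.podUID || !p.workerStarted {
		// This pod cannot be running the session's work.
		return awaitNextPod
	}
	if p.terminated || p.restarts > h.restarts {
		// The worker exited while no dispatcher was watching.
		return suspend
	}
	return watchPod
}
```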

`cma-dispatcher preflight` runs the install checks below with your own kubeconfig and exits non-zero with one sentence per failure.

`cma-dispatcher -version` prints its version and exits before it loads its configuration.
It needs no environment key or cluster.
`serve` logs the same version in its first log line.

Configuration comes from the environment (one Kubernetes Secret) plus flags; every configuration flag's default is the `CMA_DISPATCHER_*` variable of the same name, so the chart can set either.

| Variable | Flag | Default | Meaning |
|---|---|---|---|
| `ANTHROPIC_ENVIRONMENT_KEY` | — | required | environment key |
| `ANTHROPIC_ENVIRONMENT_ID` | — | required | environment the dispatcher serves |
| `ANTHROPIC_BASE_URL` | — | required | `https://api.anthropic.com` or a custom API base URL |
| `CMA_DISPATCHER_NAMESPACE` | `-namespace` | service-account mount | namespace of the sandboxes |
| `CMA_DISPATCHER_API_VERSION` | `-api-version` | `v1beta1` | `agents.x-k8s.io` version: `v1beta1`, `v1alpha1`, or `auto` to ask the cluster at start, which needs `-claim-mode` |
| `CMA_DISPATCHER_CLAIM_MODE` | `-claim-mode` | `direct` under `v1alpha1`, else `sandbox_claim` | `sandbox_claim` takes a Sandbox from the warm pool through a SandboxClaim, and is refused under `v1alpha1`; `direct` creates it with no claim, for a cluster that bans projected tokens in a sandbox |
| `CMA_DISPATCHER_SANDBOX_TEMPLATE` | `-sandbox-template` | `cma-sandbox` | SandboxTemplate the direct path builds Sandboxes from |
| `CMA_DISPATCHER_WARM_POOL` | `-warm-pool` | `cma-sandbox` | SandboxWarmPool claims check out from |
| `CMA_DISPATCHER_SANDBOX_SERVICE_ACCOUNT` | `-sandbox-service-account` | `cma-sandbox` | ServiceAccount of the sandbox pods; `default` is refused |
| `CMA_DISPATCHER_TOKEN_AUDIENCE` | `-token-audience` | `cma-dispatcher` | audience of the pods' projected tokens |
| `CMA_DISPATCHER_LISTEN` | `-listen` | `:8443` | HTTPS listen address |
| `CMA_DISPATCHER_TLS_CERT_FILE` / `CMA_DISPATCHER_TLS_KEY_FILE` | `-tls-cert-file` / `-tls-key-file` | `/etc/cma-dispatcher/tls/tls.{crt,key}` | serving certificate and key |
| `CMA_DISPATCHER_API_REQUEST_TIMEOUT` | `-api-request-timeout` | `30s` | time one CMA API request may take before it fails |
| `CMA_DISPATCHER_HANDOFF_WAIT` | `-handoff-wait` | `120s` | time for a session to reach a running pod that collects its work item; the queue's reclaim window is twice this |
| `CMA_DISPATCHER_SWEEP_INTERVAL` | `-sweep-interval` | `5m` | how often sandboxes are checked against the API |
| `CMA_DISPATCHER_RETENTION_DAYS` | `-retention-days` | `0` (off) | delete suspended sandboxes idle longer than this |
| `CMA_DISPATCHER_WORKSPACE_CLAIM_SIZE` | `-workspace-claim-size` | `10Gi` | direct path: size of each session's `/workspace` claim; `0` backs `/workspace` with an emptyDir a suspend discards |
| `CMA_DISPATCHER_WORKSPACE_STORAGE_CLASS` | `-workspace-storage-class` | empty (cluster default) | direct path: StorageClass of that claim |
| `CMA_DISPATCHER_MAX_CONCURRENT_HANDOFFS` | `-max-concurrent-handoffs` | `0` | sessions provisioned at once; `0` reads the warm pool's replicas, or 8 when that fails |
| `CMA_DISPATCHER_LOG_FORMAT` | `-log-format` | `text` | `text` or `json` |
| `CMA_DISPATCHER_DISPATCHER_SERVICE_ACCOUNT`, `CMA_DISPATCHER_DEPLOYMENT`, `CMA_DISPATCHER_SERVICE_HOST`, `CMA_DISPATCHER_SKIP_NETWORK_PROBE` | same names | `cma-dispatcher`, `cma-dispatcher`, `cma-dispatcher:8443`, `false` | preflight only |
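
One way to get this precedence (flag, then variable, then built-in default) with the standard `flag` package is sketched below for two of the settings.
`config`, `envName` and `loadConfig` are hypothetical names.

```go
package main

import (
	"flag"
	"fmt"
	"strings"
	"time"
)

// config is a hypothetical subset of the dispatcher's settings.
type config struct {
	listen      string
	handoffWait time.Duration
}

// envName maps "handoff-wait" to "CMA_DISPATCHER_HANDOFF_WAIT".
func envName(flagName string) string {
	return "CMA_DISPATCHER_" + strings.ToUpper(strings.ReplaceAll(flagName, "-", "_"))
}

// loadConfig applies the environment first, so command-line flags override it.
func loadConfig(args []string, getenv func(string) string) (config, error) {
	var c config
	fs := flag.NewFlagSet("cma-dispatcher", flag.ContinueOnError)
	fs.StringVar(&c.listen, "listen", ":8443", "HTTPS listen address")
	fs.DurationVar(&c.handoffWait, "handoff-wait", 120*time.Second, "handoff wait")

	var envErr error
	fs.VisitAll(func(f *flag.Flag) {
		if v := getenv(envName(f.Name)); v != "" && envErr == nil {
			if err := f.Value.Set(v); err != nil {
				envErr = fmt.Errorf("%s: %w", envName(f.Name), err)
			}
		}
	})
	if envErr != nil {
		return config{}, envErr
	}
	if err := fs.Parse(args); err != nil {
		return config{}, err
	}
	return c, nil
}
```

A caller would pass `os.Args[1:]` and `os.Getenv`.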

Do not set `http2debug=1` or `http2debug=2` in `GODEBUG` wherever the dispatcher runs with real credentials.
With either value, Go writes to standard error each header of every HTTP/2 request the dispatcher sends, values included.
It also writes up to 256 bytes of each HTTP/2 body chunk the dispatcher receives.
The environment key, the Kubernetes token and work item secrets from the CMA API can then reach the log.
Under `preflight` the Kubernetes token is your kubeconfig's, if it uses one.
With `http2debug=2`, Go also writes each header the dispatcher receives and up to 256 bytes of each body chunk it sends.
Pod tokens and assignment nonces, and the start of each work item the dispatcher hands out, can then reach the log too.
While the setting is on, `serve` and `preflight` each log a line like this at startup:

```
level=WARN msg="GODEBUG http2debug is on: the HTTP/2 debug lines on standard error can include credentials from headers and bodies; remove http2debug from GODEBUG wherever real credentials are in use"
```
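
A startup check that emits such a warning might look like this sketch.
The function names are hypothetical, and the substring match is an assumption chosen to err on the side of warning.

```go
package main

import (
	"log/slog"
	"os"
	"strings"
)

// http2DebugOn reports whether a GODEBUG value contains http2debug=1 or =2.
// Assumption: a plain substring match is enough.
func http2DebugOn(godebug string) bool {
	return strings.Contains(godebug, "http2debug=1") ||
		strings.Contains(godebug, "http2debug=2")
}

// warnHTTP2Debug logs one warning when the setting is on.
func warnHTTP2Debug(logger *slog.Logger) {
	if http2DebugOn(os.Getenv("GODEBUG")) {
		logger.Warn("GODEBUG http2debug is on: the HTTP/2 debug lines on standard error " +
			"can include credentials from headers and bodies; remove http2debug from " +
			"GODEBUG wherever real credentials are in use")
	}
}
```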

## What one work item does

1. The session handle's name is derived from the session id: lowercased, non-alphanumeric runs replaced by `-`, cut so that twelve hex digits of `sha256(session id)` still fit a 63-character label. This names the SandboxClaim on the claim path and the Sandbox itself on the direct path.
2. The handle is created with labels `anthropic.com/session-id` and `app.kubernetes.io/managed-by: cma-dispatcher`, and no lifetime that would delete the session's volume.
   An existing handle is reused only when it carries both labels for this session; a suspended Sandbox is set back to running.
   The labels are only as trustworthy as the namespace's writers, since whoever can create claims can also label them.

   On the direct path the Sandbox is created from the template, and its `fetch` container reads a per-sandbox nonce Secret that the Sandbox owns; an existing Sandbox is reused only while the dispatcher still holds its nonce.
   After a restart the dispatcher holds no nonces and is not allowed to read Secrets back.
   While such a Sandbox's pod still exists, the handoff fails and the work item is redelivered, since the pod may be running a turn.
   A handoff is recorded on the handle only after a collection (step 4), so on a Sandbox found after a restart a missing record does not show that an existing pod holds no work.

   Once the pod is gone, a Sandbox with no recorded handoff and no stored workspace claim is deleted so the next handoff recreates it.
   One stored with a claim, or past its first collection, is kept and re-armed: the dispatcher suspends it if it is not already suspended, writes a fresh nonce Secret and points the `fetch` container at it, so the resumed pod starts with the new nonce.
   A Sandbox stored with a workspace claim is kept even without a recorded handoff, since its volume may already hold a turn's files whose record never landed; whether it has a claim is read from the stored Sandbox, because `-workspace-claim-size` may have been set to `0` after it was created.
   A pod built before the `fetch` container was pointed at the new Secret presents a nonce the dispatcher does not hold and is refused.
   Any failed read while resolving such a Sandbox fails the handoff.
3. The dispatcher waits for the claim's Sandbox to be Ready (on the claim path) and for its pod to be Running, then records a work item keyed by the pod UID.
   The pod must be named by the Sandbox's `agents.x-k8s.io/pod-name` annotation or after the Sandbox, be controlled by the Sandbox, have been created no earlier than the Sandbox's last resume, and not be terminating.
4. The pod's `fetch` container calls `GET /work-item`; the dispatcher acks the work item only after that call succeeds, and stamps `anthropic.com/last-active` on the claim.
   If the pod never asks within the handoff wait, the dispatcher drops the work item it recorded for the pod and leaves the queue to redeliver it.
   The poll's reclaim window is twice the handoff wait, and a redelivered item whose pod still holds it is acked at once.
   The work id is the session id, and the API queues the item again on a message to a session whose worker has exited, so once the pod's worker is gone the same id is handed off afresh, resuming the suspended Sandbox.
   The handoff (the pod's UID and its worker's restart count) is recorded on the claim only after the pod has collected the item, so a claim never records a handoff that did not complete.
   The ack waits for that record: an acked item never comes again, and a dispatcher restarted with the claim unrecorded would judge the pod that holds the token stale and suspend it mid-turn.
   A pod that already collected a work item is never given another: its worker still runs that item or has exited without running another, so a new item is left for the pod that follows the suspend.
5. The dispatcher watches the pod's `worker` container. When it exits after the handoff (a restart, or a terminated state), the dispatcher asks the API about the session. If the session has ended or is gone, the claim is deleted with its Sandbox, pod and volume; otherwise the claim is stamped `anthropic.com/last-active` and the Sandbox is suspended, which deletes the pod and keeps the volume.
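
One of the rules above can be sketched as a pure function: the direct path's decision in step 2 for a Sandbox whose nonce was lost in a restart.
The function name is hypothetical.

```go
package main

// afterRestart decides what to do with a Sandbox whose nonce is not held.
func afterRestart(podExists, handoffRecorded, storedClaim bool) string {
	switch {
	case podExists:
		return "fail" // the pod may be running a turn; let the item be redelivered
	case !handoffRecorded && !storedClaim:
		return "delete" // nothing to keep; the next handoff recreates it
	default:
		return "re-arm" // suspend, write a fresh nonce Secret, repoint fetch
	}
}
```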

At most `-max-concurrent-handoffs` sessions are provisioned at a time; the loop does not poll while that many are in flight.
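
One way to get that behavior is a counting semaphore taken before each poll, as in this sketch.
`handoffLimit`, `runLoop` and their callbacks are hypothetical.

```go
package main

import "sync"

// handoffLimit resolves the flag: 0 reads the pool's replicas, or 8 on failure.
func handoffLimit(flagValue int, poolReplicas func() (int, error)) int {
	if flagValue > 0 {
		return flagValue
	}
	n, err := poolReplicas()
	if err != nil {
		return 8
	}
	return n
}

// runLoop polls until poll reports false, with at most limit handoffs in flight.
func runLoop(limit int, poll func() (string, bool), handoff func(string)) {
	slots := make(chan struct{}, limit)
	var wg sync.WaitGroup
	for {
		slots <- struct{}{} // blocks here, before polling, while all slots are taken
		item, ok := poll()
		if !ok {
			<-slots
			break
		}
		wg.Add(1)
		go func(item string) {
			defer wg.Done()
			defer func() { <-slots }()
			handoff(item)
		}(item)
	}
	wg.Wait()
}
```

Taking the slot before the poll means no item is pulled from the queue while its reclaim window would run down waiting for capacity.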

## HTTPS routes

Routes are exact-path, exact-method. `GET /healthz` is unauthenticated and answers 200.
`GET /work-item` authenticates the caller according to the claim mode.
On the claim path it verifies the bearer token with a Kubernetes TokenReview for the `-token-audience` value (`cma-dispatcher` by default): the token must verify for that audience, belong to `system:serviceaccount:<namespace>:<sandbox service account>`, and carry `authentication.kubernetes.io/pod-uid`.
On the direct path it reads the `X-CMA-Assignment-Nonce` header and accepts the request only when the nonce matches a live sandbox (constant-time compare), the request's TCP peer address is that sandbox's pod's address, and the pod is observed Running; a deleted pod or a changed address is refused, and every ambiguity fails closed.
Nothing but the resolved pod UID selects the work item.
The route returns `{"session_id","work_id","secret","base_url","environment_id"}`, where `secret` is the work queue's secret payload verbatim.
A 404 means nothing is assigned to the pod yet and the caller should retry; a 410 means the pod's work item is closed and it must not expect another.
The same verified pod gets the same work item again until the dispatcher closes it, which happens when the pod's worker exits or the pod is gone.
The work item counts as collected only once the response has been written to the connection; a failed write keeps it for the retry.
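
A minimal sketch of a direct-path caller that follows these status codes.
It is not the `fetch` container's code: the names, the attempt limit and retrying on transport errors are assumptions, and `secret` is kept as raw JSON to avoid assuming its shape.

```go
package main

import (
	"encoding/json"
	"errors"
	"fmt"
	"io"
	"net/http"
)

type workItem struct {
	SessionID     string          `json:"session_id"`
	WorkID        string          `json:"work_id"`
	Secret        json.RawMessage `json:"secret"`
	BaseURL       string          `json:"base_url"`
	EnvironmentID string          `json:"environment_id"`
}

var errClosed = errors.New("work item closed")

// nonceGetter returns a function that performs one GET /work-item.
func nonceGetter(c *http.Client, dispatcherURL, nonce string) func() (int, []byte, error) {
	return func() (int, []byte, error) {
		req, err := http.NewRequest(http.MethodGet, dispatcherURL+"/work-item", nil)
		if err != nil {
			return 0, nil, err
		}
		req.Header.Set("X-CMA-Assignment-Nonce", nonce)
		resp, err := c.Do(req)
		if err != nil {
			return 0, nil, err
		}
		defer resp.Body.Close()
		body, err := io.ReadAll(resp.Body)
		return resp.StatusCode, body, err
	}
}

// collect retries on 404 and transport errors, and stops on 410.
func collect(get func() (int, []byte, error), wait func(), attempts int) (workItem, error) {
	for i := 0; i < attempts; i++ {
		status, body, err := get()
		switch {
		case err != nil, status == http.StatusNotFound:
			wait() // retrying is safe: the same pod gets the same item again
		case status == http.StatusOK:
			var item workItem
			err := json.Unmarshal(body, &item)
			return item, err
		case status == http.StatusGone:
			return workItem{}, errClosed
		default:
			return workItem{}, fmt.Errorf("unexpected status %d", status)
		}
	}
	return workItem{}, errors.New("no work item after all attempts")
}
```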

## Sweep

Every sweep interval the dispatcher asks the API about each managed claim's session and deletes the claim, running pod included, when the API answers 404 `not_found_error` with the message `Session not found: <id>`, or reports the session `terminated`.
Any other answer keeps the claim: a rejected key, an outage, or any other 404, such as the page of a proxy in front of the API or the API's answer to an organization without the beta.
With `-retention-days N`, a suspended claim whose `anthropic.com/last-active` annotation is older than N days is deleted too; a claim without a parsable annotation is never counted as old.
A session whose handoff is in flight is left alone by both rules, and a handoff that resumes a suspended sandbox stamps `anthropic.com/last-active` first.
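
The sweep rules for one claim can be sketched as follows.
The types are hypothetical.

```go
package main

import "time"

// claim and apiAnswer are hypothetical summaries of the inputs.
type claim struct {
	sessionID        string
	suspended        bool
	handoffInFlight  bool
	lastActive       time.Time // the annotation's value
	lastActiveParsed bool      // false when the annotation is missing or unparsable
}

type apiAnswer struct {
	status        int
	errType       string
	message       string
	sessionStatus string
}

// sessionRuleDeletes applies the session rule.
func sessionRuleDeletes(c claim, a apiAnswer) bool {
	if c.handoffInFlight {
		return false
	}
	// Only this exact 404 proves the session is gone; a proxy's 404 does not.
	gone := a.status == 404 && a.errType == "not_found_error" &&
		a.message == "Session not found: "+c.sessionID
	return gone || (a.status == 200 && a.sessionStatus == "terminated")
}

// retentionRuleDeletes applies the retention rule.
func retentionRuleDeletes(c claim, retentionDays int) bool {
	if c.handoffInFlight || retentionDays <= 0 || !c.suspended {
		return false
	}
	if !c.lastActiveParsed {
		return false // an unparsable annotation never counts as old
	}
	return time.Since(c.lastActive) > time.Duration(retentionDays)*24*time.Hour
}
```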

## By path and API version

The API version sets how a Sandbox is suspended: `spec.operatingMode` (`Suspended` / `Running`) on `v1beta1`, `spec.replicas` (`0` / `1`) on `v1alpha1`.
Under `-api-version auto` the dispatcher takes `v1beta1` when the cluster serves `sandboxes` and `sandboxtemplates` at that version, `v1alpha1` when it serves both at that one, and otherwise does not start.
It asks once, at start, so a dispatcher that took `v1alpha1` needs a restart when the cluster stops serving it.
`auto` needs `-claim-mode`, so that an upgrade of the cluster cannot change the path.
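
The version choice and the suspend field it selects might be sketched like this.
The function names and the `served` map (standing in for API discovery) are hypothetical.

```go
package main

import (
	"errors"
)

// pickVersion prefers v1beta1; served maps a version to the resources it serves.
func pickVersion(served map[string]map[string]bool) (string, error) {
	for _, v := range []string{"v1beta1", "v1alpha1"} {
		if served[v]["sandboxes"] && served[v]["sandboxtemplates"] {
			return v, nil
		}
	}
	return "", errors.New("no version serves both sandboxes and sandboxtemplates")
}

// suspendSpec returns the spec field that suspends or resumes a Sandbox.
func suspendSpec(version string, suspend bool) (map[string]any, error) {
	spec := map[string]any{}
	switch version {
	case "v1beta1":
		spec["operatingMode"] = "Running"
		if suspend {
			spec["operatingMode"] = "Suspended"
		}
	case "v1alpha1":
		spec["replicas"] = 1
		if suspend {
			spec["replicas"] = 0
		}
	default:
		return nil, errors.New("unknown API version")
	}
	return spec, nil
}
```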

On the claim path, which exists on `v1beta1` alone, the dispatcher creates a SandboxClaim naming `spec.warmPoolRef`.
On the direct path it uses no warm pool. It creates a running Sandbox from the template with `shutdownPolicy: Retain`, the fetch container reading a fresh nonce Secret owned by the Sandbox.
The add-on's `v1alpha1` SandboxTemplate schema stores no `volumeClaimTemplates`, so the dispatcher copies none from the template at either version.
The Sandbox schema does store them, so the dispatcher writes its own `workspace` claim (`-workspace-claim-size`, 10 GiB by default, from `-workspace-storage-class` or the cluster default) onto each Sandbox, and the controller creates a PVC owned by the Sandbox and binds it to the worker's mount by name.
That PVC survives a suspend, is rebound on resume, and is deleted with the Sandbox.
A template that defines its own `workspace` volume keeps it.
With `-workspace-claim-size 0` the mount is backed by an explicit emptyDir instead, and `/workspace` is lost with the suspended pod.
The Sandbox carries the same `anthropic.com/session-id` label and handoff annotations a claim would, so the loop treats it as its own session handle.
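
The choice of `/workspace` backing can be sketched as below.
`workspaceBacking` is a hypothetical name, and the `ReadWriteOnce` access mode is an assumption.

```go
package main

// workspaceBacking returns how /workspace is backed and the object to add, if any.
func workspaceBacking(templateHasWorkspace bool, size, class string) (string, map[string]any) {
	if templateHasWorkspace {
		return "template", nil // the template's own volume is kept
	}
	if size == "0" {
		// A pod volume; its contents are lost on suspend.
		return "emptyDir", map[string]any{"name": "workspace", "emptyDir": map[string]any{}}
	}
	spec := map[string]any{
		"accessModes": []string{"ReadWriteOnce"}, // assumption
		"resources":   map[string]any{"requests": map[string]any{"storage": size}},
	}
	if class != "" {
		// Leaving the field out lets the cluster default apply.
		spec["storageClassName"] = class
	}
	// A volumeClaimTemplates entry, matched to the worker's mount by name.
	return "claim", map[string]any{
		"metadata": map[string]any{"name": "workspace"},
		"spec":     spec,
	}
}
```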

## Preflight checks

The claim path's checks:

1. `agents.x-k8s.io/<version>` serves `sandboxes` and `extensions.agents.x-k8s.io/<version>` serves `sandboxclaims`, `sandboxtemplates`, `sandboxwarmpools`.
2. The SandboxWarmPool's `sandboxTemplateRef` names the SandboxTemplate the next checks inspect, since session pods come from the pool's template.
3. The SandboxTemplate's `runtimeClassName` resolves to a RuntimeClass whose handler is `runsc` or `gvisor` (gVisor) or a Kata handler.
4. The SandboxTemplate, as the cluster stores it, carries `networkPolicyManagement: Unmanaged`.
5. The token and `fetch` setup:
   - The pod leaves `shareProcessNamespace` unset or false.
   - The pod sets `automountServiceAccountToken: false`.
   - The SandboxTemplate has a `fetch` container that mounts the projected token volume and a `worker` container.
   - No container reads a Secret of type `kubernetes.io/service-account-token`.
   - No container other than `fetch`, init containers included, mounts the projected token volume or the CA, under any volume name, or sets any of `CMA_DISPATCHER_URL`, `CMA_SA_TOKEN_FILE`, `CMA_CA_FILE`.
6. Network policy enforcement: not implemented in this version; the check fails with that sentence unless `-skip-network-probe` turns it into a warning. Verify by hand that a sandbox pod cannot reach another sandbox pod, `169.254.169.254` or the cluster's API server and can reach the dispatcher at the `-service-host` value.
7. Each volume claim template's StorageClass (or the cluster default) exists; `Retain` is a warning.
8. The namespace carries `pod-security.kubernetes.io/enforce: restricted`.
9. The dispatcher Deployment has `replicas: 1` and strategy `Recreate`.
10. `work/stats` succeeds with the environment key.
11. The dispatcher ServiceAccount is allowed each verb below and may create TokenReviews (checked with SubjectAccessReviews).

On the direct path the checks differ in these ways:

- The API check requires only `sandboxes` and `sandboxtemplates`.
- The warm-pool check is dropped.
- The token/fetch check (5) becomes a check of the template:
  - The pod leaves `shareProcessNamespace` unset or false.
  - The pod sets `automountServiceAccountToken: false`.
  - The template has `fetch` and `worker` containers.
  - No volume projects a service-account token, ClusterTrustBundle or PodCertificate.
  - No volume uses a hostPath.
  - Every volume is an emptyDir, configMap, secret or persistentVolumeClaim volume, or a projected volume with a configMap or secret source.
  - Every container, init containers included, has a cpu and a memory limit.
  - No container carries the environment key as an env of that name, a valueFrom, an envFrom, or a mounted Secret or ConfigMap. A Secret or ConfigMap the check cannot read counts as carrying it.
  - No container reads a Secret of type `kubernetes.io/service-account-token` by mount, envFrom or env valueFrom. A Secret the check cannot read counts as one.
  - No container but `fetch` sets any of `CMA_DISPATCHER_URL`, `CMA_SA_TOKEN_FILE`, `CMA_CA_FILE`.
- The storage-class check (7) becomes a check of how `/workspace` is backed:
  - A template `workspace` volume backed by a persistentVolumeClaim passes.
  - A template `workspace` volume with any other source warns that a suspend discards `/workspace`. That warning stands even with a workspace claim size configured.
  - With no template `workspace` volume and a workspace claim size configured, the claim's StorageClass (or the cluster default) must exist. `Retain` is a warning.
  - With neither a template volume nor a claim size, a warning says an emptyDir backs `/workspace` and a suspend discards it.
- The Sandbox the dispatcher would create from the template, nonce Secret reference included, passes a dry-run create. No field may be dropped by the served schema.
- The RBAC check drops TokenReview.
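
The order of the cases in the direct path's `/workspace` check matters, since a template volume wins over a configured claim size.
A sketch, with hypothetical names and inputs already read from the cluster:

```go
package main

// storageClass is a hypothetical summary of the named or default StorageClass.
type storageClass struct {
	reclaimPolicy string
}

// checkWorkspace returns "pass", "warn" or "fail".
// templateSource is the template's workspace volume source, "" if it has none;
// class is nil when no such StorageClass exists.
func checkWorkspace(templateSource string, claimConfigured bool, class *storageClass) string {
	switch {
	case templateSource == "persistentVolumeClaim":
		return "pass"
	case templateSource != "":
		return "warn" // a suspend discards /workspace, whatever the claim size
	case !claimConfigured:
		return "warn" // an emptyDir backs /workspace
	case class == nil:
		return "fail"
	case class.reclaimPolicy == "Retain":
		return "warn"
	default:
		return "pass"
	}
}
```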

## RBAC the binary needs

Namespaced Role, claim path:

| API group | resource | verbs |
|---|---|---|
| `extensions.agents.x-k8s.io` | `sandboxclaims` | create, get, list, watch, delete, patch |
| `extensions.agents.x-k8s.io` | `sandboxwarmpools` | get |
| `agents.x-k8s.io` | `sandboxes` | get, list, watch, patch |
| `""` | `pods` | get, list, watch |

Plus a ClusterRoleBinding to `system:auth-delegator` for TokenReview.
On the direct path the dispatcher instead needs `sandboxes` (create, get, list, watch, patch, delete), `sandboxtemplates` (get) and `secrets` (create), and no SandboxClaim, warm-pool, or TokenReview access.
The chart's Role carries the claim path's grants, and only `platform: gke` adds the direct path's, so the upstream installs never hold verbs they do not use.
`create` is the only Secrets verb: the dispatcher writes each sandbox's nonce Secret once and can never read, change, or delete one, and each nonce Secret is garbage-collected through its ownerReference to its Sandbox.
Because the dispatcher cannot delete Secrets, each re-arm after a restart leaves the Sandbox's earlier nonce Secret in place until the Sandbox itself is deleted.
`patch` on the session handle is for the `anthropic.com/last-active` annotation; `patch` on `sandboxes` suspends and resumes; `watch` on `pods` is how a worker's exit is seen.
